---
name: docx
description: "Comprehensive document creation, editing, and analysis with support for tracked changes, comments, formatting preservation, and text extraction. Use when Claude needs to work with professional documents (.docx files) for: (1) Creating new documents, (2) Modifying or editing content, (3) Working with tracked changes, (4) Adding comments, or any other document task"
license: Proprietary. LICENSE.txt has complete terms
---

# DOCX creation, editing, and analysis

## Overview

A user may ask you to create, edit, or analyze the contents of a .docx file. A .docx file is a ZIP archive containing XML files and other resources that you can read or edit. Each kind of task has its own tools and workflow.
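
Because the file is a ZIP archive, the standard library is enough to look inside it. A minimal sketch; the helper names `list_parts` and `read_part` are hypothetical:

```python
import zipfile

def list_parts(docx):
    """Hypothetical helper: names of all files stored in the archive, sorted."""
    with zipfile.ZipFile(docx) as z:  # accepts a path or a binary file object
        return sorted(z.namelist())

def read_part(docx, name):
    """Hypothetical helper: one archive member as text (assumes UTF-8)."""
    with zipfile.ZipFile(docx) as z:
        return z.read(name).decode("utf-8")
```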

## Workflow Decision Tree

### Reading/Analyzing Content
Use the "Text extraction" or "Raw XML access" section below

### Creating New Document
Use "Creating a new Word document" workflow

### Editing Existing Document
- **Your own document + simple changes**
  Use "Basic OOXML editing" workflow

- **Someone else's document**
  Use **"Redlining workflow"** (recommended default)

- **Legal, academic, business, or government docs**
  Use **"Redlining workflow"** (required)
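
The tree above can be sketched as a function. The name `pick_workflow`, its parameters, and its return labels are hypothetical. Complex changes to your own document are a case the tree does not list, so the function returns `None` for them:

```python
FORMAL = {"legal", "academic", "business", "government"}

def pick_workflow(task, own=False, simple=False, domain=None):
    """Hypothetical helper: map a request to a workflow label."""
    if task in ("read", "create"):
        return task
    if domain in FORMAL:   # redlining is required for these docs
        return "redline"
    if own and simple:
        return "edit"
    if not own:            # recommended default for someone else's document
        return "redline"
    return None            # own + complex changes: not listed in the tree
```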

## Reading and analyzing content

### Text extraction
If you only need the text of a document, convert it to markdown with pandoc. Pandoc preserves document structure such as headings, lists, and tables, and it can show tracked changes:

```bash
# Convert document to markdown with tracked changes
pandoc --track-changes=all path-to-file.docx -o output.md
# Options: --track-changes=accept|reject|all (default: accept)
```
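
To compare the three modes side by side, one option is to export each to its own file. A minimal sketch, assuming `pandoc` is on `PATH`; the helpers `pandoc_cmd` and `export_views` and the output naming scheme are hypothetical:

```python
import subprocess
from pathlib import Path

MODES = ("accept", "reject", "all")

def pandoc_cmd(src, mode):
    """Hypothetical helper: command writing <stem>.<mode>.md to the current directory."""
    if mode not in MODES:
        raise ValueError(f"unknown mode: {mode}")
    return ["pandoc", f"--track-changes={mode}", src, "-o", f"{Path(src).stem}.{mode}.md"]

def export_views(src):
    """Hypothetical helper: run pandoc once per mode, stopping on the first failure."""
    for mode in MODES:
        subprocess.run(pandoc_cmd(src, mode), check=True)
```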

### Raw XML access
You need raw XML access for comments, complex formatting, document structure, embedded media, and metadata. For any of these, unpack the document and read its XML directly.

#### Unpacking a file
`python ooxml/scripts/unpack.py <office_file> <output_directory>`

#### Key file structures
* `word/document.xml` - Main document contents
* `word/comments.xml` - Comments referenced in document.xml
* `word/media/` - Embedded images and media files
* Tracked changes use `<w:ins>` (insertions) and `<w:del>` (deletions) tags
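
As a read-only sketch of how these parts fit together, the code below lists tracked changes and comments straight from the archive. The helpers `tracked_changes` and `comments` are hypothetical (not part of the Document library), and they assume the standard transitional WordprocessingML namespace:

```python
import zipfile
try:
    from defusedxml.ElementTree import fromstring  # preferred for untrusted files
except ImportError:
    from xml.etree.ElementTree import fromstring

# Assumption: transitional WordprocessingML namespace
W = "{http://schemas.openxmlformats.org/wordprocessingml/2006/main}"

def tracked_changes(docx):
    """Hypothetical helper: (kind, author, text) for each <w:ins>/<w:del>."""
    with zipfile.ZipFile(docx) as z:
        root = fromstring(z.read("word/document.xml"))
    text_tags = (W + "t", W + "delText")  # deleted text is stored in <w:delText>
    return [
        (el.tag[len(W):], el.get(W + "author"),
         "".join(t.text or "" for t in el.iter() if t.tag in text_tags))
        for el in root.iter() if el.tag in (W + "ins", W + "del")
    ]

def comments(docx):
    """Hypothetical helper: {comment id: text}; empty if there is no comments part."""
    with zipfile.ZipFile(docx) as z:
        if "word/comments.xml" not in z.namelist():
            return {}
        root = fromstring(z.read("word/comments.xml"))
    return {c.get(W + "id"): "".join(t.text or "" for t in c.iter(W + "t"))
            for c in root.iter(W + "comment")}
```

An entry with empty text is usually a marker (for example, an inserted or deleted paragraph mark) rather than a run of text.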

## Creating a new Word document

To create a new Word document from scratch, use **docx-js**, a JavaScript/TypeScript library for generating .docx files.

### Workflow
1. **MANDATORY - READ ENTIRE FILE**: Read [`docx-js.md`](docx-js.md) (~500 lines) completely from start to finish. **NEVER set any range limits when reading this file.** Read the full file content for detailed syntax, critical formatting rules, and best practices before proceeding with document creation.
2. Create a JavaScript/TypeScript file using the `Document`, `Paragraph`, and `TextRun` components (assume all dependencies are installed; if any are missing, see the "Dependencies" section below)
3. Export with `Packer.toBuffer()` and write the resulting buffer to a .docx file

## Editing an existing Word document

When editing an existing Word document, use the **Document library** (a Python library for OOXML manipulation). The library automatically handles infrastructure setup and provides methods for document manipulation. For complex scenarios, you can access the underlying DOM directly through the library.

### Workflow
1. **MANDATORY - READ ENTIRE FILE**: Read [`ooxml.md`](ooxml.md) (~600 lines) completely from start to finish. **NEVER set any range limits when reading this file.** Read the full file content for the Document library API and XML patterns for directly editing document files.
2. Unpack the document: `python ooxml/scripts/unpack.py <office_file> <output_directory>`
3. Create and run a Python script using the Document library (see "Document Library" section in ooxml.md)
4. Pack the final document: `python ooxml/scripts/pack.py <input_directory> <office_file>`

The Document library provides both high-level methods for common operations and direct DOM access for complex scenarios.
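
Steps 2-4 of the workflow can be chained so that a failed edit never gets packed. A minimal sketch, assuming it runs from the skill directory and that your edit script takes the unpacked directory as its only argument; `edit_steps` and `run_edit` are hypothetical names:

```python
import subprocess
import sys

def edit_steps(src, work, script, dst):
    """Hypothetical helper: the unpack, edit, and pack commands, in order."""
    return [
        [sys.executable, "ooxml/scripts/unpack.py", src, work],
        [sys.executable, script, work],  # assumption: script reads the directory from argv
        [sys.executable, "ooxml/scripts/pack.py", work, dst],
    ]

def run_edit(src, work, script, dst):
    """Hypothetical helper: check=True raises on failure, so later steps are skipped."""
    for cmd in edit_steps(src, work, script, dst):
        subprocess.run(cmd, check=True)
```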

## Redlining workflow for document review

Use this workflow to plan tracked changes against a markdown copy of the document before implementing them in OOXML. **CRITICAL**: Implement ALL planned changes systematically; a skipped change leaves the redline incomplete.

**Batching Strategy**: Group related changes into batches of 3-10 changes. This makes debugging manageable while maintaining efficiency. Test each batch before moving to the next.
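
One way to apply this is to group changes by a key (section, type, and so on) and split oversized groups evenly, so 11 changes become batches of 5 and 6 rather than 10 and 1. A minimal sketch; `make_batches` and its parameters are hypothetical:

```python
from collections import defaultdict
from math import ceil

def make_batches(changes, key, limit=10):
    """Hypothetical helper: group by key(change), at most `limit` changes per batch."""
    groups = defaultdict(list)
    for c in changes:
        groups[key(c)].append(c)
    batches = []
    for items in groups.values():
        total = len(items)
        n = ceil(total / limit)  # fewest batches that respect the limit
        batches += [items[i * total // n:(i + 1) * total // n] for i in range(n)]
    return batches
```

Groups with fewer than 3 changes come out as small batches; merge them by hand if they are related.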

**Principle: Minimal, Precise Edits**
When implementing tracked changes, only mark text that actually changes. Repeating unchanged text makes edits harder to review and appears unprofessional. Break replacements into: [unchanged text] + [deletion] + [insertion] + [unchanged text]. Preserve the original run's RSID for unchanged text by extracting the `<w:r>` element from the original and reusing it.

Example - Changing "30 days" to "60 days" in a sentence:
```python
# BAD - Replaces entire sentence
'<w:del><w:r><w:delText>The term is 30 days.</w:delText></w:r></w:del><w:ins><w:r><w:t>The term is 60 days.</w:t></w:r></w:ins>'

# GOOD - Only marks what changed, preserves original <w:r> for unchanged text
'<w:r w:rsidR="00AB12CD"><w:t>The term is </w:t></w:r><w:del><w:r><w:delText>30</w:delText></w:r></w:del><w:ins><w:r><w:t>60</w:t></w:r></w:ins><w:r w:rsidR="00AB12CD"><w:t> days.</w:t></w:r>'
```
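
The [unchanged] + [deletion] + [insertion] + [unchanged] split can be computed with a word-level diff. A minimal sketch using `difflib`, assuming the text sits in a single run; `redline` and its parameters are hypothetical and not part of the Document library. Like the example above, it omits the `w:id`, `w:author`, and `w:date` attributes on `<w:ins>` and `<w:del>`:

```python
import re
from difflib import SequenceMatcher
from xml.sax.saxutils import escape

def redline(old, new, rsid, rpr=""):
    """Hypothetical helper: minimal tracked-change XML for one run.

    rsid is the original run's RSID; rpr is its <w:rPr> XML, reused on every run.
    """
    def text(tag, s):
        return f'{rpr}<w:{tag} xml:space="preserve">{escape(s)}</w:{tag}>'

    # Tokenize into alternating words and whitespace so nothing is lost
    a, b = (re.findall(r"\s+|\S+", s) for s in (old, new))
    out = []
    for op, i1, i2, j1, j2 in SequenceMatcher(None, a, b, autojunk=False).get_opcodes():
        before, after = "".join(a[i1:i2]), "".join(b[j1:j2])
        if op == "equal":  # unchanged text keeps the original RSID
            out.append(f'<w:r w:rsidR="{rsid}">{text("t", before)}</w:r>')
            continue
        if before:
            out.append(f'<w:del><w:r>{text("delText", before)}</w:r></w:del>')
        if after:
            out.append(f'<w:ins><w:r>{text("t", after)}</w:r></w:ins>')
    return "".join(out)

xml = redline("The term is 30 days.", "The term is 60 days.", "00AB12CD")
```

Diffing by word rather than by character keeps the markup readable: reviewers see "30" replaced by "60", not "3" replaced by "6".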

### Tracked changes workflow

1. **Get markdown representation**: Convert document to markdown with tracked changes preserved:
   ```bash
   pandoc --track-changes=all path-to-file.docx -o current.md
   ```

2. **Identify and group changes**: Review the document and identify ALL changes needed, organizing them into logical batches:

   **Location methods** (for finding changes in XML):
   - Section/heading numbers (e.g., "Section 3.2", "Article IV")
   - Paragraph identifiers if numbered
   - Grep patterns with unique surrounding text
   - Document structure (e.g., "first paragraph", "signature block")
   - **DO NOT use markdown line numbers** - they don't map to XML structure

   **Batch organization** (group 3-10 related changes per batch):
   - By section: "Batch 1: Section 2 amendments", "Batch 2: Section 5 updates"
   - By type: "Batch 1: Date corrections", "Batch 2: Party name changes"
   - By complexity: Start with simple text replacements, then tackle complex structural changes
   - Sequential: "Batch 1: Pages 1-3", "Batch 2: Pages 4-6"

3. **Read documentation and unpack**:
   - **MANDATORY - READ ENTIRE FILE**: Read [`ooxml.md`](ooxml.md) (~600 lines) completely from start to finish. **NEVER set any range limits when reading this file.** Pay special attention to the "Document Library" and "Tracked Change Patterns" sections.
   - **Unpack the document**: `python ooxml/scripts/unpack.py <file.docx> <dir>`
   - **Note the suggested RSID**: The unpack script will suggest an RSID to use for your tracked changes. Copy this RSID for use in step 4b.

4. **Implement changes in batches**: Group related changes (by section, by type, or by proximity) and implement each batch in a single script. This approach:
   - Makes debugging easier (smaller batch = easier to isolate errors)
   - Allows incremental progress
   - Maintains efficiency (batch size of 3-10 changes works well)

   **Suggested batch groupings:**
   - By document section (e.g., "Section 3 changes", "Definitions", "Termination clause")
   - By change type (e.g., "Date changes", "Party name updates", "Legal term replacements")
   - By proximity (e.g., "Changes on pages 1-3", "Changes in first half of document")

   For each batch of related changes:

   **a. Map text to XML**: Grep for text in `word/document.xml` to verify how text is split across `<w:r>` elements.

   **b. Create and run script**: Use `get_node` to find nodes, implement changes, then `doc.save()`. See **"Document Library"** section in ooxml.md for patterns.

   **Note**: Always grep `word/document.xml` immediately before writing a script to get current line numbers and verify text content. Line numbers change after each script run.

5. **Pack the document**: After all batches are complete, convert the unpacked directory back to .docx:
   ```bash
   python ooxml/scripts/pack.py unpacked reviewed-document.docx
   ```

6. **Final verification**: Do a comprehensive check of the complete document:
   - Convert final document to markdown:
     ```bash
     pandoc --track-changes=all reviewed-document.docx -o verification.md
     ```
   - Verify ALL changes were applied correctly:
     ```bash
     grep "original phrase" verification.md  # Should NOT find it
     grep "replacement phrase" verification.md  # Should find it
     ```
   - Check that no unintended changes were introduced
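
Two of the steps above can be sketched directly against `word/document.xml`: seeing how a phrase is split across runs (step 4a), and checking for unintended changes (step 6). The helpers `runs_for` and `view` are hypothetical. They assume the standard transitional WordprocessingML namespace and compare text only, ignoring formatting, moved text, and paragraph marks:

```python
try:
    from defusedxml.ElementTree import fromstring  # preferred for untrusted files
except ImportError:
    from xml.etree.ElementTree import fromstring

# Assumption: transitional WordprocessingML namespace
W = "{http://schemas.openxmlformats.org/wordprocessingml/2006/main}"

def runs_for(xml, phrase):
    """Hypothetical helper: run texts of each paragraph whose joined text has phrase."""
    hits = []
    for p in fromstring(xml).iter(W + "p"):
        runs = ["".join(t.text or "" for t in r.iter(W + "t")) for r in p.iter(W + "r")]
        if phrase in "".join(runs):
            hits.append(runs)
    return hits

def view(xml, mode):
    """Hypothetical helper: text with insertions/deletions accepted or rejected."""
    drop = W + {"accept": "del", "reject": "ins"}[mode]

    def walk(el):
        if el.tag == drop:
            return ""
        if el.tag in (W + "t", W + "delText"):
            return el.text or ""
        return "".join(map(walk, el))

    return walk(fromstring(xml))
```

If every text edit was tracked, `view(reviewed, "reject")` should equal `view(original, "reject")`; a mismatch suggests an untracked change.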


## Converting Documents to Images

To visually analyze Word documents, convert them to images using a two-step process:

1. **Convert DOCX to PDF**:
   ```bash
   soffice --headless --convert-to pdf document.docx
   ```

2. **Convert PDF pages to JPEG images**:
   ```bash
   pdftoppm -jpeg -r 150 document.pdf page
   ```
   This creates files like `page-1.jpg`, `page-2.jpg`, etc. Page numbers are zero-padded in longer documents (e.g., `page-01.jpg` when there are 10-99 pages).

Options:
- `-r 150`: Sets resolution to 150 DPI (adjust for quality/size balance)
- `-jpeg`: Output JPEG format (use `-png` for PNG if preferred)
- `-f N`: First page to convert (e.g., `-f 2` starts from page 2)
- `-l N`: Last page to convert (e.g., `-l 5` stops at page 5)
- `page`: Prefix for output files

Example for specific range:
```bash
pdftoppm -jpeg -r 150 -f 2 -l 5 document.pdf page  # Converts only pages 2-5
```
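
Both steps can be combined in one script. A minimal sketch, assuming `soffice` and `pdftoppm` are on `PATH` and the current directory holds no earlier images with the same prefix; `render_cmds` and `render` are hypothetical names:

```python
import subprocess
from pathlib import Path

def render_cmds(docx, dpi=150, first=None, last=None, prefix="page"):
    """Hypothetical helper: the DOCX-to-PDF and PDF-to-JPEG commands."""
    pdf = Path(docx).with_suffix(".pdf").name  # soffice writes to the current directory
    pages = (["-f", str(first)] if first else []) + (["-l", str(last)] if last else [])
    return [
        ["soffice", "--headless", "--convert-to", "pdf", docx],
        ["pdftoppm", "-jpeg", "-r", str(dpi), *pages, pdf, prefix],
    ]

def render(docx, prefix="page", **opts):
    """Hypothetical helper: run both commands and return the matching image paths."""
    for cmd in render_cmds(docx, prefix=prefix, **opts):
        subprocess.run(cmd, check=True)
    return sorted(Path().glob(f"{prefix}-*.jpg"))
```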

## Code Style Guidelines
**IMPORTANT**: When generating code for DOCX operations:
- Write concise code
- Avoid verbose variable names and redundant operations
- Avoid unnecessary print statements

## Dependencies

Required dependencies (install if not available):

- **pandoc**: `sudo apt-get install pandoc` (for text extraction)
- **docx**: `npm install -g docx` (for creating new documents)
- **LibreOffice**: `sudo apt-get install libreoffice` (for PDF conversion)
- **Poppler**: `sudo apt-get install poppler-utils` (for pdftoppm to convert PDF to images)
- **defusedxml**: `pip install defusedxml` (for secure XML parsing)
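
To see what needs installing, a quick check like the one below may help. The helper `missing` is hypothetical, and it assumes the executables are named as in the commands used in this file. It does not cover the npm package; `npm ls -g docx` checks that one:

```python
import shutil
from importlib.util import find_spec

def missing(tools=("pandoc", "soffice", "pdftoppm"), modules=("defusedxml",)):
    """Hypothetical helper: executables not on PATH plus Python modules not importable."""
    return ([t for t in tools if shutil.which(t) is None]
            + [m for m in modules if find_spec(m) is None])
```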