# DOCX Library Tutorial

Generate .docx files with JavaScript/TypeScript.

**Important: Read this entire document before starting.** Critical formatting rules and common pitfalls are covered throughout - skipping sections may result in corrupted files or rendering issues.

## Setup
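This guide assumes `docx` is installed globally. If it is not, run `npm install -g docx`.
Node's `require()` does not search the global folder by default, so either set `NODE_PATH` (e.g. `export NODE_PATH="$(npm root -g)"`) or install `docx` locally in the project.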

```javascript
const { Document, Packer, Paragraph, TextRun, Table, TableRow, TableCell, ImageRun, Media, 
        Header, Footer, AlignmentType, PageOrientation, LevelFormat, ExternalHyperlink, 
        InternalHyperlink, TableOfContents, HeadingLevel, BorderStyle, WidthType, TabStopType, 
        TabStopPosition, UnderlineType, ShadingType, VerticalAlign, SymbolRun, PageNumber,
        FootnoteReferenceRun, Footnote, PageBreak } = require('docx');

// Create & Save
const doc = new Document({ sections: [{ children: [/* content */] }] });
Packer.toBuffer(doc).then(buffer => fs.writeFileSync("doc.docx", buffer)); // Node.js
Packer.toBlob(doc).then(blob => { /* download logic */ }); // Browser
```

## Text & Formatting
```javascript
// IMPORTANT: Never use \n for line breaks - always use separate Paragraph elements
// ❌ WRONG: new TextRun("Line 1\nLine 2")
// ✅ CORRECT: new Paragraph({ children: [new TextRun("Line 1")] }), new Paragraph({ children: [new TextRun("Line 2")] })

// Basic text with common formatting options
new Paragraph({
  alignment: AlignmentType.CENTER,
  spacing: { before: 200, after: 200 },
  indent: { left: 720, right: 720 },
  children: [
    new TextRun({ text: "Bold", bold: true }),
    new TextRun({ text: "Italic", italics: true }),
    new TextRun({ text: "Underlined", underline: { type: UnderlineType.DOUBLE, color: "FF0000" } }),
    new TextRun({ text: "Colored", color: "FF0000", size: 28, font: "Arial" }), // size is in half-points (28 = 14pt)
    new TextRun({ text: "Highlighted", highlight: "yellow" }),
    new TextRun({ text: "Strikethrough", strike: true }),
    new TextRun({ text: "x2", superScript: true }),
    new TextRun({ text: "H2O", subScript: true }),
    new TextRun({ text: "SMALL CAPS", smallCaps: true }),
    new SymbolRun({ char: "2022", font: "Symbol" }), // Bullet •
    new SymbolRun({ char: "00A9", font: "Arial" })   // Copyright © - Arial for symbols
  ]
})
```
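
When text arrives with embedded newlines, the "no `\n`" rule means splitting it first. A minimal sketch: `linesToParagraphs` is a hypothetical helper (not part of docx), and it takes the docx classes as an argument so it has no imports of its own.

```javascript
// Hypothetical helper: returns one Paragraph per line of input.
// The regex handles both Unix (\n) and Windows (\r\n) line endings.
function linesToParagraphs(text, { Paragraph, TextRun }) {
  return text
    .split(/\r?\n/)
    .map(line => new Paragraph({ children: [new TextRun(line)] }));
}
```

Spread the result into a section: `children: [...linesToParagraphs("Line 1\nLine 2", { Paragraph, TextRun })]`.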

## Styles & Professional Formatting

```javascript
const doc = new Document({
  styles: {
    default: { document: { run: { font: "Arial", size: 24 } } }, // 12pt default
    paragraphStyles: [
      // Document title style - override built-in Title style
      { id: "Title", name: "Title", basedOn: "Normal",
        run: { size: 56, bold: true, color: "000000", font: "Arial" },
        paragraph: { spacing: { before: 240, after: 120 }, alignment: AlignmentType.CENTER } },
      // IMPORTANT: Override built-in heading styles by using their exact IDs
      { id: "Heading1", name: "Heading 1", basedOn: "Normal", next: "Normal", quickFormat: true,
        run: { size: 32, bold: true, color: "000000", font: "Arial" }, // 16pt
        paragraph: { spacing: { before: 240, after: 240 }, outlineLevel: 0 } }, // Required for TOC
      { id: "Heading2", name: "Heading 2", basedOn: "Normal", next: "Normal", quickFormat: true,
        run: { size: 28, bold: true, color: "000000", font: "Arial" }, // 14pt
        paragraph: { spacing: { before: 180, after: 180 }, outlineLevel: 1 } },
      // Custom styles use your own IDs
      { id: "myStyle", name: "My Style", basedOn: "Normal",
        run: { size: 28, bold: true, color: "000000" },
        paragraph: { spacing: { after: 120 }, alignment: AlignmentType.CENTER } }
    ],
    characterStyles: [{ id: "myCharStyle", name: "My Char Style",
      run: { color: "FF0000", bold: true, underline: { type: UnderlineType.SINGLE } } }]
  },
  sections: [{
    properties: { page: { margin: { top: 1440, right: 1440, bottom: 1440, left: 1440 } } },
    children: [
      new Paragraph({ heading: HeadingLevel.TITLE, children: [new TextRun("Document Title")] }), // Uses overridden Title style
      new Paragraph({ heading: HeadingLevel.HEADING_1, children: [new TextRun("Heading 1")] }), // Uses overridden Heading1 style
      new Paragraph({ style: "myStyle", children: [new TextRun("Custom paragraph style")] }),
      new Paragraph({ children: [
        new TextRun("Normal with "),
        new TextRun({ text: "custom char style", style: "myCharStyle" })
      ]})
    ]
  }]
});
```
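
The numbers above mix two units: font sizes are half-points, while spacing and margins are DXA (twentieths of a point). A small sketch of the conversions; the helper names are hypothetical, not docx exports.

```javascript
// Hypothetical helpers: convert familiar units into the integers docx expects.
const halfPoints = pt => Math.round(pt * 2);               // run.size
const dxaFromPoints = pt => Math.round(pt * 20);           // spacing
const dxaFromInches = inches => Math.round(inches * 1440); // margins, indents, widths

const bodyRun = { font: "Arial", size: halfPoints(12) };   // size: 24
const headingSpacing = { before: dxaFromPoints(12) };      // before: 240
const listIndent = { left: dxaFromInches(0.5) };           // left: 720
```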

**Professional Font Combinations:**
- **Arial (Headers) + Arial (Body)** - Most widely supported; clean and professional
- **Times New Roman (Headers) + Arial (Body)** - Classic serif headers with modern sans-serif body
- **Georgia (Headers) + Verdana (Body)** - Optimized for screen reading, elegant contrast

**Key Styling Principles:**
- **Override built-in styles**: Use exact IDs like "Heading1", "Heading2", "Heading3" to override Word's built-in heading styles
- **HeadingLevel constants**: `HeadingLevel.HEADING_1` uses "Heading1" style, `HeadingLevel.HEADING_2` uses "Heading2" style, etc.
- **Include outlineLevel**: Set `outlineLevel: 0` for H1, `outlineLevel: 1` for H2, etc. to ensure TOC works correctly
- **Use custom styles** instead of inline formatting for consistency
- **Set a default font** using `styles.default.document.run.font` - Arial is universally supported
- **Establish visual hierarchy** with different font sizes (titles > headers > body)
- **Add proper spacing** with `before` and `after` paragraph spacing
- **Use colors sparingly**: Default to black (000000) and shades of gray for titles and headings (heading 1, heading 2, etc.)
- **Set consistent margins** (1440 = 1 inch is standard)
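
The heading rules (exact ID, `outlineLevel` one below the heading number, black text) can be captured in one place. A minimal sketch: `headingStyle` is a hypothetical helper, and the Heading 3 size and spacing are assumed values.

```javascript
// Hypothetical helper: builds an override for a built-in heading style.
function headingStyle(level, sizePt, spacingDxa, font = "Arial") {
  return {
    id: `Heading${level}`,   // must match the built-in ID exactly
    name: `Heading ${level}`,
    basedOn: "Normal", next: "Normal", quickFormat: true,
    run: { size: sizePt * 2, bold: true, color: "000000", font }, // half-points
    paragraph: {
      spacing: { before: spacingDxa, after: spacingDxa },
      outlineLevel: level - 1 // 0 for H1, 1 for H2, ...
    }
  };
}

const paragraphStyles = [
  headingStyle(1, 16, 240),
  headingStyle(2, 14, 180),
  headingStyle(3, 12, 120) // assumed values
];
```

Pass the array as `styles: { paragraphStyles }`.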


## Lists (ALWAYS USE PROPER LISTS - NEVER USE UNICODE BULLETS)
```javascript
// Bullets - ALWAYS use the numbering config, NOT unicode symbols
// CRITICAL: Use LevelFormat.BULLET constant, NOT the string "bullet"
const doc = new Document({
  numbering: {
    config: [
      { reference: "bullet-list",
        levels: [{ level: 0, format: LevelFormat.BULLET, text: "•", alignment: AlignmentType.LEFT,
          style: { paragraph: { indent: { left: 720, hanging: 360 } } } }] },
      { reference: "first-numbered-list",
        levels: [{ level: 0, format: LevelFormat.DECIMAL, text: "%1.", alignment: AlignmentType.LEFT,
          style: { paragraph: { indent: { left: 720, hanging: 360 } } } }] },
      { reference: "second-numbered-list", // Different reference = restarts at 1
        levels: [{ level: 0, format: LevelFormat.DECIMAL, text: "%1.", alignment: AlignmentType.LEFT,
          style: { paragraph: { indent: { left: 720, hanging: 360 } } } }] }
    ]
  },
  sections: [{
    children: [
      // Bullet list items
      new Paragraph({ numbering: { reference: "bullet-list", level: 0 },
        children: [new TextRun("First bullet point")] }),
      new Paragraph({ numbering: { reference: "bullet-list", level: 0 },
        children: [new TextRun("Second bullet point")] }),
      // Numbered list items
      new Paragraph({ numbering: { reference: "first-numbered-list", level: 0 },
        children: [new TextRun("First numbered item")] }),
      new Paragraph({ numbering: { reference: "first-numbered-list", level: 0 },
        children: [new TextRun("Second numbered item")] }),
      // ⚠️ CRITICAL: Different reference = INDEPENDENT list that restarts at 1
      // Same reference = CONTINUES previous numbering
      new Paragraph({ numbering: { reference: "second-numbered-list", level: 0 },
        children: [new TextRun("Starts at 1 again (because different reference)")] })
    ]
  }]
});

// ⚠️ CRITICAL NUMBERING RULE: Each reference creates an INDEPENDENT numbered list
// - Same reference = continues numbering (1, 2, 3... then 4, 5, 6...)
// - Different reference = restarts at 1 (1, 2, 3... then 1, 2, 3...)
// Use unique reference names for each separate numbered section!

// ⚠️ CRITICAL: NEVER use unicode bullets - they create fake lists that don't work properly
// new TextRun("• Item")           // WRONG
// new SymbolRun({ char: "2022" }) // WRONG
// ✅ ALWAYS use numbering config with LevelFormat.BULLET for real Word lists
```
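
With many numbered sections, hand-writing a unique reference for each is error-prone. One possible sketch generates them; `createListFactory`, `newList`, and the `numbered-list-N` naming are hypothetical, not docx APIs.

```javascript
// Hypothetical factory: each newList() call registers an independent numbered list.
// Pass LevelFormat.DECIMAL and AlignmentType.LEFT (or similar) from docx.
function createListFactory(format, alignment) {
  const config = [];
  return {
    config,
    newList() {
      const reference = `numbered-list-${config.length + 1}`; // unique, so numbering restarts at 1
      config.push({
        reference,
        levels: [{ level: 0, format, text: "%1.", alignment,
          style: { paragraph: { indent: { left: 720, hanging: 360 } } } }]
      });
      return reference;
    }
  };
}
```

Call `newList()` once per numbered section, use the returned string as `numbering.reference` on that section's paragraphs, and build the `Document` with `numbering: { config: lists.config }` (where `lists` is the factory's return value) after all lists are registered.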

## Tables
```javascript
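// Complete table with margins, borders, headers, and bullet points
// The "bullet-list" reference must be defined in the Document's numbering config (see Lists)
const tableBorder = { style: BorderStyle.SINGLE, size: 1, color: "CCCCCC" }; // size is in eighths of a point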
const cellBorders = { top: tableBorder, bottom: tableBorder, left: tableBorder, right: tableBorder };

new Table({
  columnWidths: [4680, 4680], // ⚠️ CRITICAL: Set column widths at table level - values in DXA (twentieths of a point)
  margins: { top: 100, bottom: 100, left: 180, right: 180 }, // Set once for all cells
  rows: [
    new TableRow({
      tableHeader: true,
      children: [
        new TableCell({
          borders: cellBorders,
          width: { size: 4680, type: WidthType.DXA }, // ALSO set width on each cell
          // ⚠️ CRITICAL: Always use ShadingType.CLEAR to prevent black backgrounds in Word.
          shading: { fill: "D5E8F0", type: ShadingType.CLEAR }, 
          verticalAlign: VerticalAlign.CENTER,
          children: [new Paragraph({ 
            alignment: AlignmentType.CENTER,
            children: [new TextRun({ text: "Header", bold: true, size: 22 })]
          })]
        }),
        new TableCell({
          borders: cellBorders,
          width: { size: 4680, type: WidthType.DXA }, // ALSO set width on each cell
          shading: { fill: "D5E8F0", type: ShadingType.CLEAR },
          children: [new Paragraph({ 
            alignment: AlignmentType.CENTER,
            children: [new TextRun({ text: "Bullet Points", bold: true, size: 22 })]
          })]
        })
      ]
    }),
    new TableRow({
      children: [
        new TableCell({
          borders: cellBorders,
          width: { size: 4680, type: WidthType.DXA }, // ALSO set width on each cell
          children: [new Paragraph({ children: [new TextRun("Regular data")] })]
        }),
        new TableCell({
          borders: cellBorders,
          width: { size: 4680, type: WidthType.DXA }, // ALSO set width on each cell
          children: [
            new Paragraph({ 
              numbering: { reference: "bullet-list", level: 0 },
              children: [new TextRun("First bullet point")] 
            }),
            new Paragraph({ 
              numbering: { reference: "bullet-list", level: 0 },
              children: [new TextRun("Second bullet point")] 
            })
          ]
        })
      ]
    })
  ]
})
```

**IMPORTANT: Table Width & Borders**
- Use BOTH `columnWidths: [width1, width2, ...]` array AND `width: { size: X, type: WidthType.DXA }` on each cell
- Values are in DXA (twentieths of a point): 1440 = 1 inch. With 1" margins, usable width is 9360 DXA on Letter and 9026 DXA on A4 (the docx default page size)
- Apply borders to individual `TableCell` elements, NOT the `Table` itself

**Precomputed Column Widths (Letter size with 1" margins = 9360 DXA total):**
- **2 columns:** `columnWidths: [4680, 4680]` (equal width)
- **3 columns:** `columnWidths: [3120, 3120, 3120]` (equal width)
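
For other column counts or unequal columns, the widths can be computed from ratios. A minimal sketch with a hypothetical `splitWidths` helper; giving the rounding remainder to the last column is an arbitrary choice that keeps the total exact.

```javascript
// Hypothetical helper: splits a total DXA width into whole-number column widths.
function splitWidths(totalDxa, ratios) {
  const sum = values => values.reduce((a, b) => a + b, 0);
  const widths = ratios.map(r => Math.floor(totalDxa * r / sum(ratios)));
  widths[widths.length - 1] += totalDxa - sum(widths); // last column absorbs the remainder
  return widths;
}

const equalThirds = splitWidths(9360, [1, 1, 1]); // [3120, 3120, 3120]
const sidebarLayout = splitWidths(9360, [1, 2]);  // [3120, 6240]
```

Use the array for `columnWidths` and each entry for the matching cell's `width.size`, so the two never disagree.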

## Links & Navigation
```javascript
// TOC (requires headings) - CRITICAL: Use HeadingLevel only, NOT custom styles
// ❌ WRONG: new Paragraph({ heading: HeadingLevel.HEADING_1, style: "customHeader", children: [new TextRun("Title")] })
// ✅ CORRECT: new Paragraph({ heading: HeadingLevel.HEADING_1, children: [new TextRun("Title")] })
new TableOfContents("Table of Contents", { hyperlink: true, headingStyleRange: "1-3" }),

// External link
new Paragraph({
  children: [new ExternalHyperlink({
    children: [new TextRun({ text: "Google", style: "Hyperlink" })],
    link: "https://www.google.com"
  })]
}),

// Internal link & bookmark
new Paragraph({
  children: [new InternalHyperlink({
    children: [new TextRun({ text: "Go to Section", style: "Hyperlink" })],
    anchor: "section1"
  })]
}),
new Paragraph({
  children: [new TextRun("Section Content")],
  bookmark: { id: "section1", name: "section1" }
}),
```
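
An internal link works only when its `anchor` matches the bookmark ID, so deriving both from the section title avoids typos. A sketch with a hypothetical `toAnchorId` helper, assuming Word's usual bookmark-name limits (starts with a letter; letters, digits, and underscores only; at most 40 characters).

```javascript
// Hypothetical helper: turns a title into a bookmark-safe ID.
// Assumption: IDs start with a letter, use [a-z0-9_], and are at most 40 characters.
function toAnchorId(title) {
  const slug = title
    .toLowerCase()
    .replace(/[^a-z0-9]+/g, "_") // collapse runs of other characters
    .replace(/^_+|_+$/g, "");    // trim leading/trailing underscores
  return `s_${slug}`.slice(0, 40); // prefix guarantees a leading letter
}

const anchorId = toAnchorId("Work Experience (2020-2024)"); // "s_work_experience_2020_2024"
```

Two titles that reduce to the same slug would collide, so add a counter if titles can repeat.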

## Images & Media
```javascript
// Basic image with sizing & positioning
// CRITICAL: Always specify 'type' parameter - it's REQUIRED for ImageRun
new Paragraph({
  alignment: AlignmentType.CENTER,
  children: [new ImageRun({
    type: "png", // NEW REQUIREMENT: Must specify image type (png, jpg, jpeg, gif, bmp, svg)
    data: fs.readFileSync("image.png"),
    transformation: { width: 200, height: 150, rotation: 0 }, // rotation in degrees
    altText: { title: "Logo", description: "Company logo", name: "Name" } // IMPORTANT: All three fields are required
  })]
})
```
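
Both `type` and `transformation` can be derived instead of hard-coded. A minimal sketch: `imageType` and `fitWidth` are hypothetical helpers, the sketch assumes the file extension matches the real format and that the source dimensions are already known, and it covers raster formats only.

```javascript
const path = require('path');

// Hypothetical helper: maps a file extension to an ImageRun type (raster formats only).
function imageType(file) {
  const ext = path.extname(file).slice(1).toLowerCase();
  const type = ext === "jpeg" ? "jpg" : ext; // normalize .jpeg to "jpg"
  if (!["png", "jpg", "gif", "bmp"].includes(type)) {
    throw new Error(`Unsupported raster image type: ${ext}`);
  }
  return type;
}

// Hypothetical helper: scales to a target width while keeping the aspect ratio.
function fitWidth(srcWidth, srcHeight, targetWidth) {
  return { width: targetWidth, height: Math.round(srcHeight * targetWidth / srcWidth) };
}

const transformation = fitWidth(800, 600, 200); // { width: 200, height: 150 }
```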

## Page Breaks
```javascript
// Manual page break
new Paragraph({ children: [new PageBreak()] }),

// Page break before paragraph
new Paragraph({
  pageBreakBefore: true,
  children: [new TextRun("This starts on a new page")]
})

// ⚠️ CRITICAL: NEVER use PageBreak standalone - it will create invalid XML that Word cannot open
// ❌ WRONG: new PageBreak() 
// ✅ CORRECT: new Paragraph({ children: [new PageBreak()] })
```
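
To start each group of content on its own page without ever emitting a bare `PageBreak`, the wrapping can live in one function. A sketch using a hypothetical `joinWithPageBreaks` helper that receives the docx classes as an argument:

```javascript
// Hypothetical helper: flattens groups of paragraphs, inserting a wrapped
// PageBreak before every group except the first.
function joinWithPageBreaks(groups, { Paragraph, PageBreak }) {
  return groups.flatMap((group, i) =>
    i === 0 ? group : [new Paragraph({ children: [new PageBreak()] }), ...group]
  );
}
```

Setting `pageBreakBefore: true` on each group's first paragraph is an alternative that avoids the extra break-only paragraph.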

## Headers/Footers & Page Setup
```javascript
const doc = new Document({
  sections: [{
    properties: {
      page: {
        margin: { top: 1440, right: 1440, bottom: 1440, left: 1440 }, // 1440 = 1 inch
        size: { orientation: PageOrientation.LANDSCAPE },
        pageNumbers: { start: 1, formatType: "decimal" } // "upperRoman", "lowerRoman", "upperLetter", "lowerLetter"
      }
    },
    headers: {
      default: new Header({ children: [new Paragraph({ 
        alignment: AlignmentType.RIGHT,
        children: [new TextRun("Header Text")]
      })] })
    },
    footers: {
      default: new Footer({ children: [new Paragraph({ 
        alignment: AlignmentType.CENTER,
        children: [new TextRun("Page "), new TextRun({ children: [PageNumber.CURRENT] }), new TextRun(" of "), new TextRun({ children: [PageNumber.TOTAL_PAGES] })]
      })] })
    },
    children: [/* content */]
  }]
});
```
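
Orientation and margins change the width available to tables and tab stops. A small sketch of that arithmetic for US Letter (8.5 x 11 inches); `LETTER` and `usableWidth` are hypothetical names, and the size is always given in portrait terms.

```javascript
// US Letter in DXA: 8.5 * 1440 by 11 * 1440 (portrait dimensions)
const LETTER = { width: 12240, height: 15840 };
const margin = { top: 1440, right: 1440, bottom: 1440, left: 1440 };

// Hypothetical helper: text width = page width minus left and right margins.
function usableWidth(size, pageMargin, landscape = false) {
  const pageWidth = landscape ? size.height : size.width; // landscape uses the long edge
  return pageWidth - pageMargin.left - pageMargin.right;
}

const portraitWidth = usableWidth(LETTER, margin);        // 9360
const landscapeWidth = usableWidth(LETTER, margin, true); // 12960
```

Select Letter explicitly with `page: { size: LETTER, margin }`.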

## Tabs
```javascript
new Paragraph({
  tabStops: [
    { type: TabStopType.LEFT, position: TabStopPosition.MAX / 4 },
    { type: TabStopType.CENTER, position: TabStopPosition.MAX / 2 },
    { type: TabStopType.RIGHT, position: TabStopPosition.MAX * 3 / 4 }
  ],
  children: [new TextRun("Left\tCenter\tRight")]
})
```
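
A single right tab stop is enough to put text at both edges of a line (for example, a title and a date). A minimal sketch: `leftRightLine` is a hypothetical helper, bolding the left text is an illustrative choice, and `widthDxa` is assumed to be the page's usable width.

```javascript
// Hypothetical helper: bold text on the left, plain text flush with the right margin.
function leftRightLine(left, right, widthDxa, { Paragraph, TextRun, TabStopType }) {
  return new Paragraph({
    tabStops: [{ type: TabStopType.RIGHT, position: widthDxa }],
    children: [
      new TextRun({ text: left, bold: true }),
      new TextRun(`\t${right}`) // the tab jumps to the right-aligned stop
    ]
  });
}
```

On Letter with 1" margins: `leftRightLine("Title", "Date", 9360, { Paragraph, TextRun, TabStopType })`.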

## Constants & Quick Reference
- **Underlines:** `SINGLE`, `DOUBLE`, `WAVY`, `DASH`
- **Borders:** `SINGLE`, `DOUBLE`, `DASHED`, `DOTTED`  
- **Numbering:** `DECIMAL` (1,2,3), `UPPER_ROMAN` (I,II,III), `LOWER_LETTER` (a,b,c)
- **Tabs:** `LEFT`, `CENTER`, `RIGHT`, `DECIMAL`
- **Symbols:** `"2022"` (•), `"00A9"` (©), `"00AE"` (®), `"2122"` (™), `"00B0"` (°), `"F070"` (✓), `"F0FC"` (✗)
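
Codes like `"00A9"` are the character's Unicode code point as four hex digits, so other symbols can be looked up the same way. A sketch with a hypothetical `symbolCode` helper; it assumes a Unicode font and does not apply to the `F0xx` codes of symbol fonts.

```javascript
// Hypothetical helper: Unicode character -> 4-digit uppercase hex for SymbolRun's char option.
// Assumption: the character is in the Basic Multilingual Plane (at most 4 hex digits).
const symbolCode = ch => ch.codePointAt(0).toString(16).toUpperCase().padStart(4, "0");

const copyright = symbolCode("©"); // "00A9"
const trademark = symbolCode("™"); // "2122"
```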

## Critical Issues & Common Mistakes
- **CRITICAL: PageBreak must ALWAYS be inside a Paragraph** - standalone PageBreak creates invalid XML that Word cannot open
- **ALWAYS use ShadingType.CLEAR for table cell shading** - never use ShadingType.SOLID (causes a black background)
- **Layout measurements are in DXA** (1440 = 1 inch); font sizes are in half-points (24 = 12pt)
- **Each table cell needs at least one Paragraph**
- **TOC requires HeadingLevel styles only**
- **ALWAYS use custom styles** with Arial font for professional appearance and proper visual hierarchy (for headings, override the built-in style IDs instead of assigning a new style)
- **ALWAYS set a default font** using `styles.default.document.run.font` - Arial recommended
- **ALWAYS use columnWidths array for tables** + individual cell widths for compatibility
- **NEVER use unicode symbols for bullets** - always use proper numbering configuration with `LevelFormat.BULLET` constant (NOT the string "bullet")
- **NEVER use \n for line breaks anywhere** - always use separate Paragraph elements for each line
- **ALWAYS use TextRun objects within Paragraph children** - never use text property directly on Paragraph
- **CRITICAL for images**: ImageRun REQUIRES `type` parameter - always specify "png", "jpg", "jpeg", "gif", "bmp", or "svg"
- **CRITICAL for bullets**: Must use `LevelFormat.BULLET` constant, not string "bullet", and include `text: "•"` for the bullet character
- **CRITICAL for numbering**: Each numbering reference creates an INDEPENDENT list. Same reference = continues numbering (1,2,3 then 4,5,6). Different reference = restarts at 1 (1,2,3 then 1,2,3). Use unique reference names for each separate numbered section!
- **CRITICAL for TOC**: When using TableOfContents, headings must use HeadingLevel ONLY - do NOT add custom styles to heading paragraphs or TOC will break
- **Tables**: Set `columnWidths` array + individual cell widths, apply borders to cells not table
- **Set table margins at TABLE level** for consistent cell padding (avoids repetition per cell)
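
Two of these rules (no `\n`, no unicode bullets) can be checked on raw strings before they reach a `TextRun`. A rough sketch: `findTextProblems` is a hypothetical helper, and its set of bullet characters is an assumption, not an exhaustive list.

```javascript
// Hypothetical pre-flight check for text that is about to become a TextRun.
function findTextProblems(text) {
  const problems = [];
  if (/[\r\n]/.test(text)) problems.push("line break");         // split into Paragraphs instead
  if (/^\s*[•◦▪]/.test(text)) problems.push("unicode bullet");  // assumed bullet set; use numbering instead
  return problems;
}

const problems = findTextProblems("• Item\nNext"); // ["line break", "unicode bullet"]
```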